# Agent Approval Check

Require **N human approvals** on any pull request that contains commits
authored by an AI agent (Claude, Claude Code, or any bot identity you
configure). PRs without agent activity are unaffected.

This is the same gate Anthropic runs internally on every agent-authored PR.

## What it does

When a PR is opened, pushed to, or commented on, this action:

1. Scans the PR's commits, author, and reviews for the configured agent
   identities (a committer email, the PR author's bot login, or an `APPROVED`
   review from a bot). If it finds none, it posts
   `success: No agent activity` and stops.
2. Counts distinct human approvals: the latest `APPROVED` review per login,
   plus any `/approve <head-sha>` comment whose SHA matches the current
   head. Only users with write access to the repo count (verified per user
   via the collaborators permission API); agent logins and excluded approvers
   never count.
3. Posts an `agent-approval-check` commit status (`success` once the count
   reaches `required_approvals`, otherwise `pending`) and a sticky PR
   comment explaining what's still needed.
4. Re-evaluates on every new push or comment. A push moves the head SHA,
   so earlier `/approve <old-sha>` comments are flagged stale. Approving
   reviews count toward the threshold but don't trigger a run on their own;
   they're picked up the next time the workflow runs (on a push or an
   `/approve` comment).
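
Steps 1 and 3 can be sketched as a small decision function. This is an
illustration of the logic, not the action's source: `PullRequest`,
`has_agent_activity`, and `commit_status` are hypothetical, while the
identities and the threshold are the documented defaults.

```python
from dataclasses import dataclass, field

# Documented defaults for `agent_emails` and `agent_logins`.
AGENT_EMAILS = {"noreply@anthropic.com"}
AGENT_LOGINS = {"claude[bot]", "claude-code[bot]"}


@dataclass
class PullRequest:
    """Hypothetical, simplified view of the PR metadata read from the API."""

    author: str
    committer_emails: list[str]
    # (login, state) pairs, e.g. ("alice", "APPROVED").
    reviews: list[tuple[str, str]] = field(default_factory=list)


def has_agent_activity(pr: PullRequest) -> bool:
    """Step 1: any one of the three signals marks the PR as agent-involved."""
    return (
        pr.author in AGENT_LOGINS
        or any(email in AGENT_EMAILS for email in pr.committer_emails)
        or any(
            login in AGENT_LOGINS and state == "APPROVED"
            for login, state in pr.reviews
        )
    )


def commit_status(pr: PullRequest, approvals: int, required: int = 2) -> str:
    """Step 3: map the human approval count to a status state."""
    if not has_agent_activity(pr):
        return "success"  # posted as `success: No agent activity`
    return "success" if approvals >= required else "pending"


pr = PullRequest(author="alice", committer_emails=["noreply@anthropic.com"])
print(commit_status(pr, approvals=1))  # pending
```

In this example the PR is gated even though a human opened it, because one of
its commits carries an agent committer email.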

Mark `agent-approval-check` as a **required status check** on your protected
branches and GitHub will refuse to merge until it's green.

## Setup

Copy [`examples/agent-approval-check.yml`](../examples/agent-approval-check.yml)
into `.github/workflows/` in your repo, then add `agent-approval-check` to the
required status checks on your protected branch.

This action is designed to run **alongside** GitHub's native branch
protection, not replace it. On the same protected branch you should also:

1. Require at least 1 approving review from someone with write access.
2. Enable **Dismiss stale pull request approvals when new commits are pushed**.

A workflow that runs the check looks like this:

```yaml
name: agent-approval-check
on:
  pull_request_target:
    types: [opened, synchronize, reopened, ready_for_review]
  issue_comment:
    types: [created]
permissions:
  contents: read
  pull-requests: write
  statuses: write
jobs:
  check:
    if: github.event_name != 'issue_comment' || github.event.issue.pull_request
    runs-on: ubuntu-latest
    steps:
      - uses: anthropics/claude-code-action/agent-approval-check@main
        with:
          required_approvals: 2
          agent_emails: noreply@anthropic.com
          agent_logins: claude[bot],claude-code[bot]
```
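
If you prefer to script the branch settings, the required check and the two
review rules can be set through GitHub's "update branch protection" REST
endpoint. A minimal sketch that only builds the request, assuming classic
branch protection (not rulesets); `protection_request`, the `acme/widgets`
repository, the token, and the `strict` and `enforce_admins` values are
placeholders to adjust.

```python
import json
import urllib.request


def protection_request(
    owner: str, repo: str, branch: str, token: str
) -> urllib.request.Request:
    """Hypothetical helper: build (but do not send) the protection update."""
    body = {
        "required_status_checks": {
            "strict": False,  # assumption: branches need not be up to date
            "contexts": ["agent-approval-check"],
        },
        "required_pull_request_reviews": {
            "required_approving_review_count": 1,
            "dismiss_stale_reviews": True,
        },
        "enforce_admins": True,  # assumption: apply the rules to admins too
        "restrictions": None,  # no push restrictions
    }
    url = f"https://api.github.com/repos/{owner}/{repo}/branches/{branch}/protection"
    return urllib.request.Request(
        url,
        data=json.dumps(body).encode(),
        method="PUT",
        headers={
            "Accept": "application/vnd.github+json",
            "Authorization": f"Bearer {token}",
        },
    )


# Placeholder values; pass the result to urllib.request.urlopen() to apply it.
request = protection_request("acme", "widgets", "main", "TOKEN")
```

The `PUT` overwrites these settings rather than merging them, so list any
status checks you already require in `contexts` as well.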

## Inputs

| Input                  | Default                        | Meaning                                                                                                                               |
| ---------------------- | ------------------------------ | ------------------------------------------------------------------------------------------------------------------------------------- |
| `required_approvals`   | `2`                            | Distinct human approvals needed.                                                                                                      |
| `agent_emails`         | `noreply@anthropic.com`        | Committer emails that mark a commit agent-authored.                                                                                   |
| `agent_logins`         | `claude[bot],claude-code[bot]` | Logins treated as agents (PR author or approving reviewer).                                                                           |
| `excluded_approvers`   | _(empty)_                      | Logins whose approvals never count.                                                                                                   |
| `exempt_head_branches` | _(empty)_                      | Head-branch globs that auto-pass. ⚠️ Leave empty — branch names are attacker-controlled, so this is not a safe place to encode trust. |
| `exempt_path_prefixes` | _(empty)_                      | PRs touching only these prefixes auto-pass.                                                                                           |
| `protected_bases`      | _(default branch)_             | Base branches this check gates (see threat model).                                                                                    |
| `config_file`          | _(empty)_                      | Path to an [agent-identities YAML](./agent-identities.example.yaml) replacing the inline inputs. See the warning below.               |
| `docs_url`             | this README                    | Link in the PR comment footer.                                                                                                        |
| `github_token`         | `${{ github.token }}`          | Needs `statuses:write` + `pull-requests:write`.                                                                                       |
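
`exempt_path_prefixes` applies only when every changed file matches. The sketch
below shows that rule; the function name is hypothetical.

```python
def is_path_exempt(changed_files: list[str], prefixes: list[str]) -> bool:
    """True only if every changed file starts with one of the prefixes."""
    if not prefixes:
        return False  # nothing to match against, so grant no exemption
    return all(path.startswith(tuple(prefixes)) for path in changed_files)


prefixes = ["docs/", "changelog/"]
print(is_path_exempt(["docs/setup.md"], prefixes))  # True
print(is_path_exempt(["docs/setup.md", "src/main.py"], prefixes))  # False
```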

> ⚠️ **`config_file` and checkout:** if you set `config_file`, your workflow
> must check out the **base** branch to read it (the default behaviour of
> `actions/checkout` under `pull_request_target`). Never check out the PR
> head ref: doing so would let the PR author control the config and bypass
> this check.
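
A minimal sketch of the `steps` for that setup, assuming the config lives at
`.github/agent-identities.yaml` (a hypothetical path):

```yaml
steps:
  # No `ref:` here. The default is the base branch under pull_request_target
  # and the default branch under issue_comment, neither of which the PR edits.
  - uses: actions/checkout@v6
  - uses: anthropics/claude-code-action/agent-approval-check@main
    with:
      config_file: .github/agent-identities.yaml # hypothetical path
```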

## Approving

A human counts as an approver by either:

- submitting a normal GitHub **Approve** review, or
- commenting `/approve <sha>`, where `<sha>` is the current head commit
  (12–40 hex chars). This path lets the PR author, who can't approve their
  own PR in GitHub's UI, vouch for commits an agent pushed on their behalf.
  The author's `/approve` is subject to the same write-access verification
  as any other approver's, so a fork-PR author without write access to the
  base repository is not counted. The author counts as **one** approval;
  the remaining approvals must come from other reviewers with write access.
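
Both paths feed one set of distinct logins, which can be sketched as follows.
This is not the action's implementation: `valid_approvers`, its parameters, and
the sample logins are hypothetical.

```python
import re
from typing import Callable

# The SHA in `/approve <sha>` is 12-40 hex chars.
SHA_RE = re.compile(r"[0-9a-f]{12,40}")


def valid_approvers(
    head_sha: str,
    reviews: list[tuple[str, str]],  # (login, state)
    comments: list[tuple[str, str]],  # (login, SHA given in `/approve <sha>`)
    can_write: Callable[[str], bool],  # stands in for the permission API
    ignored: set[str],  # agent logins plus `excluded_approvers`
) -> set[str]:
    approvers = {login for login, state in reviews if state == "APPROVED"}

    for login, sha in comments:
        # A SHA from before the latest push does not match the head: stale.
        if SHA_RE.fullmatch(sha) and head_sha.startswith(sha):
            approvers.add(login)

    return {login for login in approvers if login not in ignored and can_write(login)}


head = "a1b2c3d4e5f6" + "0" * 28
result = valid_approvers(
    head,
    reviews=[("bob", "APPROVED"), ("claude[bot]", "APPROVED")],
    comments=[("alice", "a1b2c3d4e5f6"), ("carol", "ffffffffffff")],
    can_write=lambda login: login in {"alice", "bob", "carol", "claude[bot]"},
    ignored={"claude[bot]"},
)
print(sorted(result))  # ['alice', 'bob']
```

Because the result is a set, someone who both reviews and comments `/approve`
still counts once.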

## Threat model

- **Tamper-proof triggers.** `pull_request_target` and `issue_comment` run
  the workflow file from the base/default branch, so the PR under review
  cannot edit this check. `pull_request_review` does **not** share this
  property (it runs from the PR's merge ref), so the example workflow omits
  it; native Approve reviews are picked up on the next `synchronize` event or
  `/approve` comment. This tamper-resistance assumes the workflow file
  itself is protected: an actor who can push workflow changes to the
  default branch can spoof any required status check, including this one,
  so protect `.github/workflows/` via branch protection or CODEOWNERS.
- **Fail-closed.** Any unhandled error exits non-zero; the required status
  stays non-success and the PR stays blocked. PRs with >100 commits are
  treated as agent-authored because the full commit list can't be verified.
- **Sibling-PR guard.** Commit statuses attach to a SHA, not a PR. The
  action refuses to post a status on a PR whose base isn't in
  `protected_bases`, and withholds `success` while another open PR to a
  protected base shares the same head commit — otherwise a green status on
  one PR would also unblock the other.
- **No checkout of PR code.** The action never checks out the PR's branch;
  it reads PR metadata via the GitHub API, so the usual
  `pull_request_target` code-execution risk does not apply.
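
The commit-count rule and the sibling-PR guard can be sketched together. All
names below are hypothetical.

```python
from typing import NamedTuple

MAX_VERIFIABLE_COMMITS = 100


class OpenPR(NamedTuple):
    """Hypothetical minimal record for an open pull request."""

    number: int
    base: str
    head_sha: str


def treat_as_agent(commit_count: int, agent_detected: bool) -> bool:
    """Fail closed: an unverifiable commit list counts as agent-authored."""
    return agent_detected or commit_count > MAX_VERIFIABLE_COMMITS


def may_post_success(
    pr: OpenPR, open_prs: list[OpenPR], protected_bases: set[str], passing: bool
) -> bool:
    """Return whether `success` may be posted on the head SHA."""
    if pr.base not in protected_bases:
        return False  # no status is posted on this PR at all
    has_sibling = any(
        other.number != pr.number
        and other.base in protected_bases
        and other.head_sha == pr.head_sha
        for other in open_prs
    )
    return passing and not has_sibling


first = OpenPR(1, "main", "abc123")
second = OpenPR(2, "release", "abc123")  # same head commit, different base
print(may_post_success(first, [first, second], {"main", "release"}, True))  # False
```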
